# AI Governance Currency Watch

**Last verified: 2026-05-10.**

> **⚠️ Staleness check.** When a skill reads this file, check the last-verified date above first. If it is more than 90 days old, treat this file as stale and verify each entry before relying on it. A stale watch list is worse than no watch list because it looks current while being wrong. If stale, say: "The currency watch was last verified [date], [N] months ago. I'm using it as a checklist of areas to search, not as a source of current status." When you update any entry, also update the last-verified date at the top.
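
The staleness check can be sketched in a few lines of Python. This is a minimal sketch, assuming the date line keeps the `Last verified: YYYY-MM-DD` form and that a "month" can be approximated as 30 days. The function name `staleness_notice` is hypothetical.

```python
import re
from datetime import date
from typing import Optional

STALE_AFTER_DAYS = 90  # threshold stated in the staleness check
DAYS_PER_MONTH = 30    # assumption: rough month length, used only for the message


def staleness_notice(text: str, today: date) -> Optional[str]:
    """Hypothetical helper: return the notice if the file is stale, else None."""
    # Assumption: the first "Last verified:" line holds an ISO-format date.
    match = re.search(r"Last verified:\s*(\d{4}-\d{2}-\d{2})", text)
    if match is None:
        raise ValueError("no 'Last verified: YYYY-MM-DD' line found")

    verified = date.fromisoformat(match.group(1))
    age_days = (today - verified).days
    if age_days <= STALE_AFTER_DAYS:  # stale means *more than* 90 days old
        return None

    months = age_days // DAYS_PER_MONTH
    return (
        f"The currency watch was last verified {verified.isoformat()}, "
        f"{months} months ago. I'm using it as a checklist of areas to search, "
        "not as a source of current status."
    )


header = "**Last verified: 2026-05-10.**"
print(staleness_notice(header, date(2026, 8, 8)))  # day 90: prints None
print(staleness_notice(header, date(2026, 8, 9)))  # day 91: prints the notice
```

A missing date line raises an error rather than returning `None`, so a file with no date is never mistaken for a current one.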

AI law moves faster than model training data. Before relying on an effective date, threshold, or obligation, verify it against a current source. These are the areas most likely to have moved:

## US state and local AI laws (enacted, effective dates shifting)

| Jurisdiction | Law | Status as of May 2026 | Verify at |
|---|---|---|---|
| Colorado | SB 24-205 (Colorado AI Act) | Effective date postponed to **June 30, 2026** (SB 25B-004). A pending automated decision-making technology (ADMT) Framework rewrite would push it to Jan 2027. | [Colorado AG](https://coag.gov) |
| Texas | TRAIGA (Texas Responsible Artificial Intelligence Governance Act) | **In force Jan 1, 2026.** Exclusive enforcement by the Texas AG, $10K–$200K per violation, 60-day cure period. | [Texas AG](https://www.texasattorneygeneral.gov) |
| Nebraska | LB 525 (Conversational AI Safety Act) | Signed April 14, 2026. Requires disclosures to minors and disclosure that the chatbot is not human. | NE Legislature |
| Maine | LD 2082 | Signed April 13, 2026. Prohibits AI-delivered therapy without licensed professional. | ME Legislature |
| Tennessee | SB 837 | "Person" in TN Code does not include AI. | TN Legislature |
| NYC | Local Law 144 | In force. Annual bias audit for AEDT in hiring/promotion. | NYC DCWP |
| Illinois | AIPA (820 ILCS 42) | Video interview consent — in force since 2020. | IL General Assembly |
| Illinois | HB 3773 (Human Rights Act AI amendment) | In force Jan 1, 2026. Employers may not use AI to discriminate in hiring, promotion, discipline, discharge. Notice required. Distinct from AIPA. | IL Dept of Human Rights |

## EU AI Act implementation

- **Digital Omnibus (provisional agreement May 7, 2026):** national sandbox deadline moved to Aug 2, 2027; transparency grace period shortened to 3 months (new deadline Dec 2, 2026); new prohibition on AI-generated non-consensual intimate imagery (NCII) and child sexual abuse material (CSAM). The provisional agreement also settled the high-risk deferrals; the final text is pending formal adoption by the Council and Parliament. `[verify adoption status]`
- **Implementing acts:** check EUR-Lex for the latest Commission implementing regulations on conformity assessment, standards, and the AI Office.
- **National transposition:** Germany, France, Netherlands, Ireland most active. Check national DPA sites.

## Federal (US)

- EEOC AI guidance (2023) still in effect. Watch for a notice-and-comment rule.
- FTC Act §5 theory is expanding: *FTC v. Humor Rainbow/OkCupid* (March 2026) frames undisclosed training-data sharing as a §5 violation.
- Executive orders change with administrations. Verify current policy.

## How to use this file

When a skill cites an effective date, threshold, or obligation in this space, it should note: "AI law is moving fast — this date/rule may have changed since my training. Verify at [source]. See `references/currency-watch.md` for the live list."

**This file goes stale.** It was current as of May 2026. Update it when a date it lists has passed or a rule it lists has changed.
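
The "date has passed" trigger can be checked mechanically. The following is a minimal sketch, assuming the upcoming dates are copied by hand from the entries in this file into a dictionary. The names `WATCHED_DATES` and `newly_passed` are hypothetical, and the dates are only as current as this file.

```python
from datetime import date
from typing import Dict, List

# Hypothetical structure; dates copied from this file as of 2026-05-10.
WATCHED_DATES: Dict[str, date] = {
    "Colorado SB 24-205 effective date": date(2026, 6, 30),
    "EU transparency deadline": date(2026, 12, 2),
    "EU national sandbox deadline": date(2027, 8, 2),
}


def newly_passed(
    watched: Dict[str, date], last_verified: date, today: date
) -> List[str]:
    """Hypothetical helper: entries whose date arrived since the last verification."""
    # Dates on or before last_verified are skipped: they were already reviewed.
    due = [(d, name) for name, d in watched.items() if last_verified < d <= today]
    return [name for _, name in sorted(due)]  # oldest date first


for entry in newly_passed(WATCHED_DATES, date(2026, 5, 10), date(2026, 12, 15)):
    print("Re-verify:", entry)
```

This catches only dates that have arrived. A rule that was amended, postponed, or repealed still has to be found by checking the source.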
